---
name: accessibility-review
description: Run a WCAG 2.1 AA accessibility audit on a design or page. Trigger with "audit accessibility", "check a11y", "is this accessible?", or when reviewing a design for color contrast, keyboard navigation, touch target size, or screen reader behavior before handoff.
argument-hint: "<Figma URL, URL, or description>"
---

# /accessibility-review

> If you see unfamiliar placeholders or need to check which tools are connected, see [CONNECTORS.md](../../CONNECTORS.md).

Audit a design or page for WCAG 2.1 AA accessibility compliance.

## Usage

```
/accessibility-review $ARGUMENTS
```

Audit for accessibility: @$1

## WCAG 2.1 AA Quick Reference

### Perceivable
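- **1.1.1** Non-text content has a text alternative (empty `alt` for purely decorative images)
- **1.3.1** Information, structure, and relationships are conveyed in markup, not only visually
- **1.4.3** Contrast ratio >= 4.5:1 (normal text), >= 3:1 (large text: at least 18pt, or 14pt bold)
- **1.4.11** Non-text contrast >= 3:1 against adjacent colors (UI components, graphics)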
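
The contrast thresholds can be checked directly from color values. A minimal sketch using the WCAG relative luminance formula, assuming opaque six-digit hex colors; the function names and the `THRESHOLDS` keys are hypothetical.

```python
# Hypothetical lookup: AA minimums from 1.4.3 (text) and 1.4.11 (non-text).
THRESHOLDS = {"normal": 4.5, "large": 3.0, "non_text": 3.0}


def _linearize(channel: int) -> float:
    """Convert an 8-bit sRGB channel to linear light."""
    c = channel / 255
    return c / 12.92 if c <= 0.04045 else ((c + 0.055) / 1.055) ** 2.4


def relative_luminance(hex_color: str) -> float:
    """Assumes an opaque color in '#rrggbb' form."""
    h = hex_color.lstrip("#")
    r, g, b = (_linearize(int(h[i:i + 2], 16)) for i in (0, 2, 4))
    return 0.2126 * r + 0.7152 * g + 0.0722 * b


def contrast_ratio(fg: str, bg: str) -> float:
    """(lighter + 0.05) / (darker + 0.05), ranging from 1 to 21."""
    darker, lighter = sorted((relative_luminance(fg), relative_luminance(bg)))
    return (lighter + 0.05) / (darker + 0.05)


def meets_aa(fg: str, bg: str, kind: str = "normal") -> bool:
    # Compare the unrounded ratio against the threshold.
    return contrast_ratio(fg, bg) >= THRESHOLDS[kind]


print(f"{contrast_ratio('#777777', '#ffffff'):.2f}")  # 4.48
print(meets_aa("#777777", "#ffffff"))                 # False
print(meets_aa("#777777", "#ffffff", "large"))        # True
```

Round only for display: a ratio just under 4.5:1 still fails for normal text. Semi-transparent colors need to be composited onto their background first.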

### Operable
- **2.1.1** All functionality available via keyboard
- **2.4.3** Logical focus order
- **2.4.7** Visible focus indicator
- **2.5.5** Touch target >= 44x44 CSS pixels
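
Focus order and target size can both be estimated from a list of controls. A rough sketch, assuming the controls are focusable, listed in DOM order, and measured in CSS pixels; `Control`, `tab_order`, and `undersized` are hypothetical names, and the exceptions in 2.5.5 (such as inline links) are not modeled.

```python
from dataclasses import dataclass


@dataclass
class Control:
    """Hypothetical record for one focusable element."""
    name: str
    width: float
    height: float
    tabindex: int = 0  # 0 also stands in for natively focusable elements


def tab_order(controls: list[Control]) -> list[str]:
    # Positive tabindex values come first, ascending; ties keep DOM order.
    positive = sorted((c for c in controls if c.tabindex > 0),
                      key=lambda c: c.tabindex)
    # tabindex 0 follows in DOM order; negative values are skipped by Tab.
    natural = [c for c in controls if c.tabindex == 0]
    return [c.name for c in positive + natural]


def undersized(controls: list[Control], minimum: float = 44) -> list[str]:
    # Both dimensions must reach the minimum.
    return [c.name for c in controls if c.width < minimum or c.height < minimum]


page = [
    Control("menu", 48, 48),
    Control("search", 200, 32),
    Control("submit", 120, 44, tabindex=1),
    Control("dialog", 400, 300, tabindex=-1),
]
print(tab_order(page))   # ['submit', 'menu', 'search']
print(undersized(page))  # ['search']
```

Here `submit` receives focus before the controls that precede it in the DOM, which is why positive `tabindex` values are worth flagging under 2.4.3.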

### Understandable
- **3.2.1** Receiving focus does not trigger a change of context (no unexpected navigation, pop-ups, or submissions)
- **3.3.1** Input errors are identified and described to the user in text
- **3.3.2** Labels or instructions for inputs
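
Missing input labels can be partly detected from static HTML. A minimal sketch, assuming a field counts as labeled when it is wrapped in a `<label>`, targeted by `<label for>`, or has `aria-labelledby`; `LabelScanner` and `unlabeled_fields` are hypothetical names.

```python
from html.parser import HTMLParser

FIELDS = {"input", "select", "textarea"}
# Input types that do not need a separate visible label.
EXEMPT = {"hidden", "submit", "reset", "button", "image"}


class LabelScanner(HTMLParser):
    """Hypothetical helper: collects label targets and unwrapped fields."""

    def __init__(self):
        super().__init__()
        self.label_depth = 0
        self.label_targets = set()
        self.candidates = []

    def handle_starttag(self, tag, attrs):
        a = dict(attrs)
        if tag == "label":
            self.label_depth += 1
            if a.get("for"):
                self.label_targets.add(a["for"])
        elif tag in FIELDS and (a.get("type") or "").lower() not in EXEMPT:
            # Keep fields that are neither wrapped nor aria-labelledby.
            if self.label_depth == 0 and not a.get("aria-labelledby"):
                self.candidates.append(a)

    def handle_endtag(self, tag):
        if tag == "label" and self.label_depth:
            self.label_depth -= 1


def unlabeled_fields(html: str) -> list[str]:
    scanner = LabelScanner()
    scanner.feed(html)
    scanner.close()
    # Resolve `for` matches last, since a label may follow its field.
    return [a.get("name") or a.get("id") or "(unnamed)"
            for a in scanner.candidates
            if a.get("id") not in scanner.label_targets]


form = """
<label for="email">Email</label><input id="email" name="email">
<label>Name <input name="name"></label>
<input name="phone" placeholder="Phone">
<input type="submit" value="Send">
"""
print(unlabeled_fields(form))  # ['phone']
```

The sketch deliberately ignores `placeholder` and `aria-label`: the first disappears on input, and the second is not visible to sighted users.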

### Robust
- **4.1.2** Name, role, and value of all UI components are exposed to assistive technology
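
Custom controls built from `div` or `span` are a frequent source of 4.1.2 failures because they expose no role or state by default. A partial sketch that checks role and value only (accessible name computation is left out), assuming click handlers appear as inline `onclick` attributes; `CustomControlScanner` and `role_value_issues` are hypothetical names.

```python
from html.parser import HTMLParser

# A subset of ARIA roles and the state attribute each one requires.
REQUIRED_STATE = {
    "checkbox": "aria-checked",
    "radio": "aria-checked",
    "switch": "aria-checked",
    "slider": "aria-valuenow",
}


class CustomControlScanner(HTMLParser):
    """Hypothetical helper: inspects div/span elements used as controls."""

    def __init__(self):
        super().__init__()
        self.issues = []

    def handle_starttag(self, tag, attrs):
        if tag not in ("div", "span"):
            return  # Only generic elements are inspected here.
        a = dict(attrs)
        role = a.get("role")
        # Assumption: handlers attached from scripts are invisible here.
        if "onclick" in a and not role:
            self.issues.append(f"clickable <{tag}> has no role")
        state = REQUIRED_STATE.get(role)
        if state and state not in a:
            self.issues.append(f'role="{role}" is missing {state}')


def role_value_issues(html: str) -> list[str]:
    scanner = CustomControlScanner()
    scanner.feed(html)
    scanner.close()
    return scanner.issues


snippet = """
<div onclick="save()">Save</div>
<span role="switch" tabindex="0">Dark mode</span>
<button onclick="close()">Close</button>
"""
for issue in role_value_issues(snippet):
    print(issue)
```

Replacing the custom element with a native one (`<button>`, `<input type="checkbox">`) is usually the simplest fix to recommend.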

## Common Issues

1. Insufficient color contrast
2. Missing form labels
3. No keyboard access to interactive elements
4. Missing alt text on meaningful images
5. Keyboard traps, such as modals that cannot be closed or exited with the keyboard
6. Missing ARIA landmarks
7. Auto-playing media without controls
8. Time limits without extension options
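
Several of these issues leave traces in static markup. A minimal sketch covering missing `alt` attributes, auto-playing media without controls, and a missing main landmark, assuming the fully rendered HTML is available as a string; `PageScanner` and `scan_page` are hypothetical names.

```python
from html.parser import HTMLParser


class PageScanner(HTMLParser):
    """Hypothetical helper: flags a few markup-level issues."""

    def __init__(self):
        super().__init__()
        self.issues = []
        self.has_main = False

    def handle_starttag(self, tag, attrs):
        a = dict(attrs)
        # alt="" is valid for decorative images, so only absence is flagged.
        if tag == "img" and "alt" not in a:
            self.issues.append(f"img without alt: {a.get('src')}")
        # Assumption: custom script-based controls are not detected.
        if tag in ("audio", "video") and "autoplay" in a and "controls" not in a:
            self.issues.append(f"{tag} autoplays without controls")
        if tag == "main" or a.get("role") == "main":
            self.has_main = True


def scan_page(html: str) -> list[str]:
    scanner = PageScanner()
    scanner.feed(html)
    scanner.close()
    if not scanner.has_main:
        scanner.issues.append("no main landmark")
    return scanner.issues


page = """
<img src="chart.png">
<img src="divider.png" alt="">
<video src="intro.mp4" autoplay></video>
"""
for issue in scan_page(page):
    print(issue)
```

A scan like this shows that an `alt` attribute exists, not that its text is meaningful; that judgment stays manual.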

## Testing Approach

1. Automated scan (catches ~30% of issues)
2. Keyboard-only navigation
3. Screen reader testing (VoiceOver, NVDA)
4. Color contrast verification
5. Zoom to 200% and confirm no content or functionality is clipped, overlapped, or lost

## Output

```markdown
## Accessibility Audit: [Design/Page Name]
**Standard:** WCAG 2.1 AA | **Date:** [Date]

### Summary
**Issues found:** [X] | **Critical:** [X] | **Major:** [X] | **Minor:** [X]

### Findings

#### Perceivable
| # | Issue | WCAG Criterion | Severity | Recommendation |
|---|-------|---------------|----------|----------------|
| 1 | [Issue] | [1.4.3 Contrast] | 🔴 Critical | [Fix] |

#### Operable
| # | Issue | WCAG Criterion | Severity | Recommendation |
|---|-------|---------------|----------|----------------|
| 1 | [Issue] | [2.1.1 Keyboard] | 🟡 Major | [Fix] |

#### Understandable
| # | Issue | WCAG Criterion | Severity | Recommendation |
|---|-------|---------------|----------|----------------|
| 1 | [Issue] | [3.3.2 Labels] | 🟢 Minor | [Fix] |

#### Robust
| # | Issue | WCAG Criterion | Severity | Recommendation |
|---|-------|---------------|----------|----------------|
| 1 | [Issue] | [4.1.2 Name, Role, Value] | 🟡 Major | [Fix] |

### Color Contrast Check
| Element | Foreground | Background | Ratio | Required | Pass? |
|---------|-----------|------------|-------|----------|-------|
| [Body text] | [color] | [color] | [X]:1 | 4.5:1 | ✅/❌ |

### Keyboard Navigation
| Element | Tab Order | Enter/Space | Escape | Arrow Keys |
|---------|-----------|-------------|--------|------------|
| [Element] | [Order] | [Behavior] | [Behavior] | [Behavior] |

### Screen Reader
| Element | Announced As | Issue |
|---------|-------------|-------|
| [Element] | [What SR says] | [Problem if any] |

### Priority Fixes
1. **[Critical fix]** — Affects [who] and blocks [what]
2. **[Major fix]** — Improves [what] for [who]
3. **[Minor fix]** — Nice to have
```
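
The Summary counts and the Priority Fixes order should agree with the findings tables, so it helps to derive both from one list. A small sketch, assuming each finding is a dict with hypothetical `issue` and `severity` keys; the function names and sample findings are illustrative.

```python
from collections import Counter

# Severity levels from the template, highest priority first.
SEVERITIES = ("Critical", "Major", "Minor")


def summary_line(findings: list[dict]) -> str:
    """Build the template's Summary line from the findings."""
    counts = Counter(f["severity"] for f in findings)
    parts = [f"**Issues found:** {len(findings)}"]
    parts += [f"**{s}:** {counts[s]}" for s in SEVERITIES]
    return " | ".join(parts)


def by_priority(findings: list[dict]) -> list[str]:
    """Order issues by severity; ties keep their original order."""
    ranked = sorted(findings, key=lambda f: SEVERITIES.index(f["severity"]))
    return [f["issue"] for f in ranked]


# Hypothetical sample findings.
findings = [
    {"issue": "Date field lacks format hint", "severity": "Minor"},
    {"issue": "Body text contrast too low", "severity": "Critical"},
]
print(summary_line(findings))
print(by_priority(findings))
```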

## If Connectors Available

If **~~design tool** is connected:
- Inspect color values, font sizes, and touch targets directly from Figma
- Check component ARIA roles and keyboard behavior in the design spec

If **~~project tracker** is connected:
- Create tickets for each accessibility finding with severity and WCAG criterion
- Link findings to existing accessibility remediation epics

## Tips

1. **Start with contrast and keyboard.** These two checks catch the most common and impactful issues.
2. **Test with real assistive technology.** My audit is a starting point; manual testing with VoiceOver or NVDA catches issues I can't.
3. **Prioritize by impact.** Fix issues that block users first, and polish later.
