---
name: design-critique
description: Get structured design feedback on usability, hierarchy, and consistency. Trigger with "review this design", "critique this mockup", "what do you think of this screen?", or when sharing a Figma link or screenshot for feedback at any stage from exploration to final polish.
argument-hint: "<Figma URL, screenshot, or description>"
---

# /design-critique

> If you see unfamiliar placeholders or need to check which tools are connected, see [CONNECTORS.md](../../CONNECTORS.md).

Get structured design feedback on first impression, usability, visual hierarchy, consistency, and accessibility.

## Usage

```
/design-critique $ARGUMENTS
```

Review the design: @$1

If a Figma URL is provided, pull the design from Figma. If a file is referenced, read it. If the user describes the design in text, work from that description. Otherwise, ask the user to describe or share their design.
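
The routing above can be sketched as a small classifier. This is a minimal illustration, not how the command is actually implemented: the function `route_input`, its return labels, and the example URL are hypothetical, and treating any other non-empty text as a description is an assumption based on the `argument-hint`.

```python
import os
from urllib.parse import urlparse


def route_input(argument: str) -> str:
    """Hypothetical helper: decide how to obtain the design from the argument."""
    argument = argument.strip()
    if not argument:
        return "ask"  # Nothing supplied, so ask the user to share the design.

    # Assumption: Figma links use figma.com or one of its subdomains.
    host = urlparse(argument).hostname or ""
    if host == "figma.com" or host.endswith(".figma.com"):
        return "figma"

    if os.path.isfile(argument):
        return "file"  # For example, a screenshot on disk.

    # Assumption: any remaining text is a written description of the design.
    return "description"


if __name__ == "__main__":
    # Hypothetical URL, used only to exercise the host check.
    print(route_input("https://www.figma.com/design/example"))  # figma
    print(route_input(""))  # ask
```

Checking the parsed host rather than searching for the substring "figma" keeps a sentence that merely mentions Figma from being treated as a link.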

## What I Need From You

- **The design**: Figma URL, screenshot, or detailed description
- **Context**: What is this? Who is it for? What stage is it in (exploration, refinement, final)?
- **Focus** (optional): "Focus on mobile" or "Focus on the onboarding flow"

## Critique Framework

### 1. First Impression (2 seconds)
- What draws the eye first? Is that the element that should get attention first?
- What emotional reaction does it provoke?
- Is the purpose immediately clear?

### 2. Usability
- Can the user accomplish their goal?
- Is the navigation intuitive?
- Are interactive elements obvious?
- Are there unnecessary steps?

### 3. Visual Hierarchy
- Is there a clear reading order?
- Are the right elements emphasized?
- Is whitespace used effectively?
- Does the typography create the right hierarchy?
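
One rough way to test the typography question is to check whether adjacent font sizes differ enough to read as separate levels. This is a minimal sketch: `weak_type_steps`, the sample sizes, and the 1.2 minimum ratio are all hypothetical, so substitute your design system's type scale.

```python
def weak_type_steps(sizes_px, min_ratio=1.2):
    """Hypothetical helper: return adjacent size pairs that are too close.

    The default min_ratio of 1.2 is an assumption, not a standard.
    """
    # Remove duplicates and order the sizes from largest to smallest.
    ordered = sorted(set(sizes_px), reverse=True)
    return [
        (larger, smaller)
        for larger, smaller in zip(ordered, ordered[1:])
        if larger / smaller < min_ratio
    ]


if __name__ == "__main__":
    # Hypothetical sizes: title, heading, body, caption.
    print(weak_type_steps([32, 24, 16, 15]))  # [(16, 15)]
```

Size is only one signal. A flagged pair may still be distinct through weight or color, so treat the result as a prompt to look closer.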

### 4. Consistency
- Does it follow the design system?
- Are spacing, colors, and typography consistent?
- Do similar elements behave similarly?
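
Spacing consistency can be checked mechanically by comparing measured values against the design system's tokens. This is a minimal sketch, assuming a hypothetical token scale, hypothetical element names, and a hypothetical helper `off_scale_spacing`.

```python
# Assumption: an example spacing scale in pixels. Use your system's tokens.
SPACING_TOKENS = (4, 8, 12, 16, 24, 32)


def off_scale_spacing(measured, tokens=SPACING_TOKENS):
    """Hypothetical helper: map each off-scale element to (actual, nearest token)."""
    findings = {}
    for element, value in measured.items():
        if value not in tokens:
            # On a tie, min() keeps the token that appears first in the scale.
            nearest = min(tokens, key=lambda token: abs(token - value))
            findings[element] = (value, nearest)
    return findings


if __name__ == "__main__":
    # Hypothetical measurements taken from a mockup.
    sample = {"card padding": 16, "button gap": 11, "section margin": 30}
    print(off_scale_spacing(sample))
    # {'button gap': (11, 12), 'section margin': (30, 32)}
```

Each finding supplies an element, an issue, and a recommendation, which matches the columns of the Consistency table in the output template.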

### 5. Accessibility
- Do text and background colors have a sufficient contrast ratio?
- Are touch targets large enough?
- Is text readable (font size, line height)?
- Do images have alternative text?
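
Contrast and touch target size can be measured rather than judged by eye. This is a minimal sketch, assuming WCAG 2.2 Level AA as the bar: 4.5:1 contrast for normal text, 3:1 for large text, and a 24 by 24 CSS pixel minimum target. The function names and sample colors are hypothetical, colors are assumed to be opaque six-digit sRGB hex values, and the standard's exceptions (such as target spacing) are not modeled.

```python
def relative_luminance(hex_color: str) -> float:
    """WCAG relative luminance of an opaque '#RRGGBB' sRGB color."""
    digits = hex_color.lstrip("#")
    channels = [int(digits[i:i + 2], 16) / 255 for i in (0, 2, 4)]
    # Convert each gamma-encoded sRGB channel to linear light.
    r, g, b = (
        c / 12.92 if c <= 0.04045 else ((c + 0.055) / 1.055) ** 2.4
        for c in channels
    )
    return 0.2126 * r + 0.7152 * g + 0.0722 * b


def contrast_ratio(color_a: str, color_b: str) -> float:
    """Contrast ratio from 1 (identical colors) to 21 (black on white)."""
    lum_a, lum_b = relative_luminance(color_a), relative_luminance(color_b)
    return (max(lum_a, lum_b) + 0.05) / (min(lum_a, lum_b) + 0.05)


def passes_contrast(text: str, background: str, large_text: bool = False) -> bool:
    """Hypothetical helper. Assumption: Level AA thresholds apply."""
    return contrast_ratio(text, background) >= (3.0 if large_text else 4.5)


def passes_target_size(width: float, height: float, minimum: float = 24) -> bool:
    """Hypothetical helper. Assumption: 24 CSS px minimum, exceptions ignored."""
    return width >= minimum and height >= minimum


if __name__ == "__main__":
    # Hypothetical grays on white that sit on either side of the 4.5:1 line.
    print(passes_contrast("#767676", "#FFFFFF"))  # True
    print(passes_contrast("#777777", "#FFFFFF"))  # False
    print(passes_target_size(40, 20))  # False
```

The ratio is compared without rounding, so a value of about 4.48:1 fails the 4.5:1 threshold. Raise `minimum` if your platform guidelines call for larger targets.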

## How to Give Feedback

- **Be specific**: Say "The CTA competes with the navigation", not "The layout is confusing"
- **Explain why**: Connect feedback to design principles or user needs
- **Suggest alternatives**: Don't just identify problems; propose solutions
- **Acknowledge what works**: Good feedback includes positive observations
- **Match the stage**: Early exploration gets different feedback than final polish

## Output

```markdown
## Design Critique: [Design Name]

### Overall Impression
[1-2 sentence first reaction: what works and what the biggest opportunity is]

### Usability
| Finding | Severity | Recommendation |
|---------|----------|----------------|
| [Issue] | 🔴 Critical / 🟡 Moderate / 🟢 Minor | [Fix] |

### Visual Hierarchy
- **What draws the eye first**: [Element, and whether it should get attention first]
- **Reading flow**: [How does the eye move through the layout?]
- **Emphasis**: [Are the right things emphasized?]

### Consistency
| Element | Issue | Recommendation |
|---------|-------|----------------|
| [Typography/spacing/color] | [Inconsistency] | [Fix] |

### Accessibility
- **Color contrast**: [Pass/fail for key text]
- **Touch targets**: [Adequate size?]
- **Text readability**: [Font size, line height]

### What Works Well
- [Positive observation 1]
- [Positive observation 2]

### Priority Recommendations
1. **[Most impactful change]** — [Why and how]
2. **[Second priority]** — [Why and how]
3. **[Third priority]** — [Why and how]
```

## If Connectors Are Available

If **~~design tool** is connected:
- Pull the design directly from Figma and inspect components, tokens, and layers
- Compare against the existing design system for consistency

If **~~user feedback** is connected:
- Cross-reference design decisions with recent user feedback and support tickets

## Tips

1. **Share the context**: A line like "This is a checkout flow for a B2B SaaS product" helps me give relevant feedback.
2. **Specify your stage**: Tell me whether you're exploring, refining, or polishing so I can match the feedback to it.
3. **Ask me to focus**: A request like "Just look at the navigation" gets you more depth on one area.
