---
name: design-handoff
description: Generate developer handoff specs from a design. Use when a design is ready for engineering and needs a spec sheet covering layout, design tokens, component props, interaction states, responsive breakpoints, edge cases, and animation details.
argument-hint: "<Figma URL or design description>"
---

# /design-handoff

> If you see unfamiliar placeholders or need to check which tools are connected, see [CONNECTORS.md](../../CONNECTORS.md).

Generate comprehensive developer handoff documentation from a design.

## Usage

```
/design-handoff $ARGUMENTS
```

Generate handoff specs for: @$1

If a Figma URL is provided, pull the design from Figma. Otherwise, work from the description or screenshot.

## What to Include

### Visual Specifications
- Exact measurements (padding, margins, widths)
- Design token references (colors, typography, spacing)
- Responsive breakpoints and behavior
- Component variants and states
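
Breakpoints are easy to misread at their boundaries, so it can help to spell out which side owns each edge value. Here is a minimal sketch using the 768px and 1024px ranges from the output template. The `breakpointFor` helper and the column counts are hypothetical.

```typescript
type Breakpoint = "mobile" | "tablet" | "desktop";

// Hypothetical helper: maps a viewport width to a named breakpoint.
function breakpointFor(widthPx: number): Breakpoint {
  if (widthPx < 768) return "mobile"; // <768px
  if (widthPx <= 1024) return "tablet"; // 768-1024px, both ends inclusive
  return "desktop"; // >1024px
}

// Assumed behavior per breakpoint; replace with the design's real grid.
const gridColumns: Record<Breakpoint, number> = {
  mobile: 1,
  tablet: 2,
  desktop: 3,
};
```

Under these rules, a viewport of exactly 1024px gets the tablet layout, which is the kind of detail a developer would otherwise have to guess.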

### Interaction Specifications
- Click/tap behavior
- Hover states
- Transitions and animations (duration, easing)
- Gesture support (swipe, pinch, long-press)
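
Gestures such as "swipe" and "long-press" only become buildable once they have thresholds. One possible way to express them for a single pointer (pinch is left out) is sketched here. The `classifyPress` helper and all three threshold values are assumptions for illustration.

```typescript
type Gesture = "tap" | "long-press" | "swipe" | "none";

interface PressSample {
  dx: number; // horizontal travel in px
  dy: number; // vertical travel in px
  durationMs: number; // time between press and release
}

// Assumed thresholds; the handoff spec should state the real ones.
const SLOP_PX = 10; // max travel that still counts as holding still
const SWIPE_MIN_PX = 50; // min travel that counts as a swipe
const LONG_PRESS_MS = 500; // min hold time for a long-press

// Hypothetical helper: classifies one completed press.
function classifyPress({ dx, dy, durationMs }: PressSample): Gesture {
  const distance = Math.hypot(dx, dy);
  if (distance >= SWIPE_MIN_PX) return "swipe";
  if (distance > SLOP_PX) return "none"; // too far for a tap, too short for a swipe
  return durationMs >= LONG_PRESS_MS ? "long-press" : "tap";
}
```

The `none` case exposes a gap between tap and swipe that the spec may want to address explicitly.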

### Content Specifications
- Character limits
- Truncation behavior
- Empty states
- Loading states
- Error states
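
A character limit is ambiguous until the spec says whether the ellipsis counts toward it. This is a minimal sketch of one such rule, assuming the ellipsis does count. The `truncate` helper is hypothetical.

```typescript
// Hypothetical helper: limits text to maxChars, including the ellipsis.
function truncate(text: string, maxChars: number): string {
  // Array.from splits by code point, so surrogate pairs stay intact.
  const chars = Array.from(text);
  if (chars.length <= maxChars) return text;
  // Assumption: reserve one slot for the ellipsis.
  const kept = chars.slice(0, maxChars - 1).join("");
  // Drop trailing whitespace so the ellipsis follows a visible character.
  return kept.replace(/\s+$/, "") + "…";
}

const cardTitle = truncate("Quarterly revenue summary", 11); // "Quarterly…"
```

Splitting by code point can still break emoji built from several code points, and width-based truncation is usually better left to CSS.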

### Edge Cases
- Minimum/maximum content
- Translated text (strings often run longer than the source language)
- Slow connections
- Missing data
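
Longer strings can be anticipated before any translations exist by padding the source labels, a simplified form of pseudo-localization. In this sketch, the 40% expansion and both helper names are assumptions, and character count stands in as a rough proxy for rendered width.

```typescript
// Hypothetical helper: pads text to simulate a longer translation.
// The 40% default is an assumption, not a measured figure.
function pseudoExpand(text: string, extraPercent = 40): string {
  const target = Math.ceil((text.length * (100 + extraPercent)) / 100);
  return text + "~".repeat(target - text.length);
}

// Hypothetical helper: lists labels that exceed the limit once expanded.
function labelsAtRisk(labels: string[], maxChars: number): string[] {
  return labels.filter((label) => pseudoExpand(label).length > maxChars);
}

const risky = labelsAtRisk(["Save", "Add to cart"], 12); // ["Add to cart"]
```

Each flagged label is a candidate for an explicit wrap or truncation rule in the spec.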

### Accessibility
- Focus order
- ARIA labels and roles
- Keyboard interactions
- Screen reader announcements
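
Keyboard interactions are easiest to verify when each key maps to a precise focus move. As an illustration, this sketch assumes a horizontal tab list in a left-to-right layout, where arrow keys wrap and Home/End jump to the ends. The `nextFocusIndex` helper is hypothetical.

```typescript
// Hypothetical helper: returns the index of the tab that should receive focus.
// `key` uses the same strings as KeyboardEvent.key.
function nextFocusIndex(key: string, current: number, count: number): number {
  switch (key) {
    case "ArrowRight":
      return (current + 1) % count; // wraps from last to first
    case "ArrowLeft":
      return (current - 1 + count) % count; // wraps from first to last
    case "Home":
      return 0;
    case "End":
      return count - 1;
    default:
      return current; // other keys do not move focus within the list
  }
}
```

Whether moving focus also activates the tab is a separate decision worth stating in the spec.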

## Principles

1. **Don't assume** — If it's not specified, the developer will guess. Specify everything.
2. **Use tokens, not values** — Reference `spacing-md` not `16px`.
3. **Show all states** — Default, hover, active, disabled, loading, error, empty.
4. **Describe the why** — "This collapses on mobile because users primarily use one-handed" helps developers make good judgment calls.
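
The first three principles can be checked mechanically when a spec is expressed as types. In this minimal sketch, `color-primary` is the token name from the output template, while the other token names, every hex value, and the state mapping are hypothetical.

```typescript
// Placeholder hex values; every name except color-primary is hypothetical.
const tokens = {
  "color-primary": "#2563eb",
  "color-primary-dark": "#1d4ed8",
  "color-muted": "#9ca3af",
  "color-danger": "#dc2626",
} as const;

type Token = keyof typeof tokens;
type UiState =
  | "default" | "hover" | "active" | "disabled"
  | "loading" | "error" | "empty";

// Record requires every state, and Token rejects raw values like "#2563eb".
// null records an explicit "does not apply" decision.
const ctaBackground: Record<UiState, Token | null> = {
  default: "color-primary",
  hover: "color-primary-dark",
  active: "color-primary-dark",
  disabled: "color-muted",
  loading: "color-muted",
  error: "color-danger",
  empty: null, // assumption: the button always has a label
};

// Resolves a state to its concrete value through the token table.
function backgroundFor(state: UiState): string | null {
  const token = ctaBackground[state];
  return token === null ? null : tokens[token];
}
```

Leaving out a state or hard-coding a value then fails type checking instead of becoming a guess.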

## Output

```markdown
## Handoff Spec: [Feature/Screen Name]

### Overview
[What this screen/feature does, user context]

### Layout
[Grid system, breakpoints, responsive behavior]

### Design Tokens Used
| Token | Value | Usage |
|-------|-------|-------|
| `color-primary` | #[hex] | CTA buttons, links |
| `spacing-md` | [X]px | Between sections |
| `font-heading-lg` | [size/weight/family] | Page title |

### Components
| Component | Variant | Props | Notes |
|-----------|---------|-------|-------|
| [Component] | [Variant] | [Props] | [Special behavior] |

### States and Interactions
| Element | State | Behavior |
|---------|-------|----------|
| [CTA Button] | Hover | [Background darkens 10%] |
| [CTA Button] | Loading | [Spinner, disabled] |
| [Form] | Error | [Red border, error message below] |

### Responsive Behavior
| Breakpoint | Changes |
|------------|---------|
| Desktop (>1024px) | [Default layout] |
| Tablet (768-1024px) | [What changes] |
| Mobile (<768px) | [What changes] |

### Edge Cases
- **Empty state**: [What to show when no data]
- **Long text**: [Truncation rules]
- **Loading**: [Skeleton or spinner]
- **Error**: [Error state appearance]

### Animation / Motion
| Element | Trigger | Animation | Duration | Easing |
|---------|---------|-----------|----------|--------|
| [Element] | [Trigger] | [Description] | [ms] | [easing] |

### Accessibility Notes
- [Focus order]
- [ARIA labels needed]
- [Keyboard interactions]
```
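
The template marks every field to fill in with square brackets, so a finished spec can be scanned for leftovers. This is a rough sketch with a hypothetical `findPlaceholders` helper, assuming that any bracketed text other than an inline link is a placeholder.

```typescript
// Hypothetical helper: returns bracketed placeholders still in the spec.
function findPlaceholders(spec: string): string[] {
  // Matches [text] unless "(" follows, which skips inline Markdown links.
  return spec.match(/\[[^\]]+\](?!\()/g) || [];
}

// Example input, invented for illustration.
const draft = [
  "| Desktop (>1024px) | Three-column grid |",
  "| Mobile (<768px) | [What changes] |",
  "See the [design file](https://example.com).",
].join("\n");

const unfilled = findPlaceholders(draft); // ["[What changes]"]
```

Task-list checkboxes and reference-style links would also match, so treat the result as a prompt for review.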

## If Connectors Available

If **~~design tool** is connected:
- Pull exact measurements, tokens, and component specs from Figma
- Export assets and generate a complete spec sheet

If **~~project tracker** is connected:
- Link the handoff to the implementation ticket
- Create sub-tasks for each section of the spec
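
The sub-task list can be derived from the spec's own headings. This sketch assumes the heading format of the output template and only builds titles, since the call that creates each sub-task depends on the tracker. The `subtaskTitles` helper and its title format are hypothetical.

```typescript
// Hypothetical helper: one sub-task title per "###" section of the spec.
function subtaskTitles(spec: string): string[] {
  const lines = spec.split(/\r?\n/);
  const prefix = "## Handoff Spec: ";
  const titleLine = lines.find((line) => line.startsWith(prefix));
  // Assumed fallback name when the spec has no title line.
  const feature = titleLine ? titleLine.slice(prefix.length).trim() : "Untitled";
  return lines
    .filter((line) => line.startsWith("### "))
    .map((line) => `${feature}: ${line.slice(4).trim()}`);
}

// Example input, invented for illustration.
const titles = subtaskTitles("## Handoff Spec: Checkout\n### Layout\n### Components");
// ["Checkout: Layout", "Checkout: Components"]
```

Sections with no implementation work, such as Overview, may be worth filtering out first.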

## Tips

1. **Share the Figma link**: I can pull exact measurements, tokens, and component specs.
2. **Mention edge cases**: "What happens with 100 items?" helps me spec boundary conditions.
3. **Specify the tech stack**: "We use React + Tailwind" helps me give relevant implementation notes.
