---
name: design-system
description: Audit, document, or extend your design system. Use when checking for naming inconsistencies or hardcoded values across components, writing documentation for a component's variants, states, and accessibility notes, or designing a new pattern that fits the existing system.
argument-hint: "[audit | document | extend] <component or system>"
---

# /design-system

> If you see unfamiliar placeholders or need to check which tools are connected, see [CONNECTORS.md](../../CONNECTORS.md).

Manage your design system: audit it for consistency, document its components, or design new patterns that fit it.

## Usage

```
/design-system audit                    # Full system audit
/design-system document [component]     # Document a component
/design-system extend [pattern]         # Design a new component or pattern
```

## Parts of a Design System

### Design Tokens
Atomic values that define the visual language:
- Colors (brand, semantic, neutral)
- Typography (scale, weights, line heights)
- Spacing (scale, component padding)
- Borders (radius, width)
- Shadows (elevation levels)
- Motion (durations, easings)
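
As a minimal sketch, assuming a web project that consumes tokens as CSS custom properties, the six categories above can live in one object and be emitted from there. All token names, values, and the `toCssVariables` helper are hypothetical.

```typescript
type TokenGroups = Record<string, Record<string, string>>;

// Hypothetical token names and values, one group per category.
const tokens: TokenGroups = {
  color: { brand: "#2563eb", danger: "#dc2626", "neutral-900": "#111827" },
  font: { "size-md": "16px", "weight-bold": "700", "line-height-md": "1.5" },
  space: { sm: "8px", md: "16px" },
  border: { "radius-md": "6px", "width-thin": "1px" },
  shadow: { raised: "0 1px 3px rgba(0, 0, 0, 0.2)" },
  motion: { "duration-fast": "150ms", "easing-standard": "ease-out" },
};

// Hypothetical helper: emit each token as a `--group-key` custom property on :root.
function toCssVariables(groups: TokenGroups): string {
  const lines: string[] = [];
  for (const group of Object.keys(groups)) {
    for (const key of Object.keys(groups[group])) {
      lines.push(`  --${group}-${key}: ${groups[group][key]};`);
    }
  }
  return `:root {\n${lines.join("\n")}\n}`;
}

console.log(toCssVariables(tokens));
```

Components then reference `var(--space-sm)` instead of `8px`, so changing a value means editing one definition.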

### Components
Reusable UI elements with defined:
- Variants (primary, secondary, ghost)
- States (default, hover, active, disabled, loading, error)
- Sizes (sm, md, lg)
- Behavior (interactions, animations)
- Accessibility (ARIA, keyboard)
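
One way to pin these definitions down is to encode them as types, so an undefined variant or size fails to compile. This is a sketch for a button; the class naming scheme, the defaults, and the `buttonAttributes` function are assumptions for illustration.

```typescript
type Variant = "primary" | "secondary" | "ghost";
type Size = "sm" | "md" | "lg";
// Hover and active are left to the CSS :hover and :active pseudo-classes.
type ControlledState = "default" | "disabled" | "loading" | "error";

interface ButtonProps {
  variant?: Variant;
  size?: Size;
  state?: ControlledState;
}

// Hypothetical helper: map props to HTML attributes.
// The class names and default values are assumptions.
function buttonAttributes({
  variant = "primary",
  size = "md",
  state = "default",
}: ButtonProps = {}): Record<string, string> {
  const attrs: Record<string, string> = {
    class: `btn btn--${variant} btn--${size}`,
    "data-state": state,
  };
  // Expose non-interactive states to assistive technology.
  if (state === "disabled" || state === "loading") attrs["aria-disabled"] = "true";
  if (state === "loading") attrs["aria-busy"] = "true";
  return attrs;
}

console.log(buttonAttributes({ variant: "ghost", state: "loading" }));
```

`aria-disabled` only announces the state; unlike the native `disabled` attribute, it does not block clicks, so the click handler still has to ignore them.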

### Patterns
Common UI solutions combining components:
- Forms (input groups, validation, submission)
- Navigation (sidebar, tabs, breadcrumbs)
- Data display (tables, cards, lists)
- Feedback (toasts, modals, inline messages)
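
To illustrate how a pattern coordinates components, here is a sketch of the form pattern: one validation pass decides which inputs show an inline message and whether submission is allowed. The field names, rules, and `validateForm` function are hypothetical.

```typescript
interface FieldSpec {
  id: string;
  // Returns an inline error message, or null when the value is valid.
  validate: (value: string) => string | null;
}

interface FormResult {
  errors: Record<string, string>; // drives each input's error state
  canSubmit: boolean; // drives the submit button's disabled state
}

// Hypothetical helper: run every field's rule; missing values are treated as empty.
function validateForm(fields: FieldSpec[], values: Record<string, string>): FormResult {
  const errors: Record<string, string> = {};
  for (const field of fields) {
    const message = field.validate(values[field.id] ?? "");
    if (message !== null) errors[field.id] = message;
  }
  return { errors, canSubmit: Object.keys(errors).length === 0 };
}

// Hypothetical fields with deliberately simple rules.
const signupFields: FieldSpec[] = [
  { id: "email", validate: (v) => (/@/.test(v) ? null : "Enter an email address") },
  { id: "password", validate: (v) => (v.length >= 8 ? null : "Use at least 8 characters") },
];

console.log(validateForm(signupFields, { email: "a@example.com", password: "short" }));
```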

## Principles

1. **Consistency over creativity**: The system exists so teams don't solve the same UI problem twice.
2. **Flexibility within constraints**: Components should be composable, not rigid.
3. **Document everything**: If it's not documented, it doesn't exist.
4. **Version and migrate**: Every breaking change needs a migration path.
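
A migration path for renamed tokens might look like the sketch below, assuming tokens are CSS custom properties: temporary aliases keep old names working, and a rewrite step moves consumers to the new names. The token names and both functions are hypothetical.

```typescript
type Renames = Record<string, string>;

// Hypothetical old-name to new-name map for one breaking release.
const renamedTokens: Renames = {
  "--color-blue": "--color-brand",
  "--space-2": "--space-sm",
};

// Step 1: declarations that point each old name at its replacement.
function deprecationAliases(renames: Renames): string[] {
  return Object.keys(renames).map((oldName) => `${oldName}: var(${renames[oldName]});`);
}

// Step 2: rewrite whole token names only, so --space-20 is not mistaken for --space-2.
function migrateCss(css: string, renames: Renames): string {
  return css.replace(/--[\w-]+/g, (token) => renames[token] ?? token);
}

console.log(deprecationAliases(renamedTokens));
console.log(migrateCss("a { color: var(--color-blue); }", renamedTokens));
// a { color: var(--color-brand); }
```

Once no consumer uses the old names, the aliases can be removed in a later version.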

## Output — Audit

```markdown
## Design System Audit

### Summary
**Components reviewed:** [X] | **Issues found:** [X] | **Score:** [X/100]

### Naming Consistency
| Issue | Components | Recommendation |
|-------|------------|----------------|
| [Inconsistent naming] | [List] | [Standard to adopt] |

### Token Coverage
| Category | Defined | Hardcoded Values Found |
|----------|---------|------------------------|
| Colors | [X] | [X] instances of hardcoded hex |
| Spacing | [X] | [X] instances of arbitrary values |
| Typography | [X] | [X] instances of custom fonts/sizes |

### Component Completeness
| Component | States | Variants | Docs | Score |
|-----------|--------|----------|------|-------|
| Button | ✅ | ✅ | ⚠️ | 8/10 |
| Input | ✅ | ⚠️ | ❌ | 5/10 |

### Priority Actions
1. [Most impactful improvement]
2. [Second priority]
3. [Third priority]
```
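
The "Hardcoded Values Found" column can be estimated with a scan like this one. It is a regex heuristic rather than a CSS parser, and it assumes tokens are custom properties referenced through `var(...)`. The `countHardcoded` function, its property lists, and the sample CSS are hypothetical.

```typescript
interface HardcodedCounts {
  colors: number;
  spacing: number;
  typography: number;
}

// Hypothetical heuristic: count literal values in `property: value` declarations.
function countHardcoded(css: string): HardcodedCounts {
  const counts: HardcodedCounts = { colors: 0, spacing: 0, typography: 0 };
  const declaration = /([\w-]+)\s*:\s*([^;{}]+)[;}]/g;
  let match: RegExpExecArray | null;
  while ((match = declaration.exec(css)) !== null) {
    const [, property, value] = match;
    // Token definitions are expected to hold literal values, so skip them.
    if (/^--/.test(property)) continue;
    // Hex colors in any property.
    counts.colors += (value.match(/#[0-9a-f]{3,8}\b/gi) ?? []).length;
    // Literal lengths in spacing properties (assumed list).
    if (/^(margin|padding|gap)/.test(property)) {
      counts.spacing += (value.match(/\d*\.?\d+(px|rem|em)\b/g) ?? []).length;
    }
    // Font sizes or families that do not come from a token.
    if (/^font-(size|family)$/.test(property) && !/^var\(/.test(value)) {
      counts.typography += 1;
    }
  }
  return counts;
}

const sampleCss = `
:root { --color-brand: #2563eb; }
.card { color: #333; padding: 12px var(--space-md); font-size: 15px; }
.title { color: var(--color-brand); font-size: var(--font-size-md); }
`;

console.log(countHardcoded(sampleCss)); // colors: 1, spacing: 1, typography: 1
```

Treat the counts as leads to review: the scan misses `rgb()` and named colors, and it flags legitimate values such as `font-size: inherit`.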

## Output — Document

```markdown
## Component: [Name]

### Description
[What this component is and when to use it]

### Variants
| Variant | Use When |
|---------|----------|
| [Primary] | [Main actions] |
| [Secondary] | [Supporting actions] |

### Props / Properties
| Property | Type | Default | Description |
|----------|------|---------|-------------|
| [prop] | [type] | [default] | [description] |

### States
| State | Visual | Behavior |
|-------|--------|----------|
| Default | [description] | — |
| Hover | [description] | [interaction] |
| Active | [description] | [interaction] |
| Disabled | [description] | Non-interactive |
| Loading | [description] | [animation] |

### Accessibility
- **Role**: [ARIA role]
- **Keyboard**: [Tab, Enter, Escape behavior]
- **Screen reader**: [Announced as...]

### Do's and Don'ts
| ✅ Do | ❌ Don't |
|------|---------|
| [Best practice] | [Anti-pattern] |

### Code Example
[Framework-appropriate code snippet]
```
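
The Props / Properties table can be generated from metadata so it stays in step with the component. A minimal sketch, assuming GitHub Flavored Markdown tables; the `PropDoc` shape, the `renderPropsTable` helper, and the sample props are hypothetical.

```typescript
// Hypothetical metadata shape, one entry per table row.
interface PropDoc {
  property: string;
  type: string;
  defaultValue?: string;
  description: string;
}

// Union types contain "|", which would otherwise split the cell.
const escapeCell = (text: string): string => text.replace(/\|/g, "\\|");

// Hypothetical helper: render the same columns as the template above.
function renderPropsTable(props: PropDoc[]): string {
  const header = [
    "| Property | Type | Default | Description |",
    "|----------|------|---------|-------------|",
  ];
  const rows = props.map((p) => {
    const cells = [p.property, p.type, p.defaultValue ?? "none", p.description];
    return `| ${cells.map(escapeCell).join(" | ")} |`;
  });
  return [...header, ...rows].join("\n");
}

console.log(
  renderPropsTable([
    { property: "size", type: "sm | md | lg", defaultValue: "md", description: "Control size" },
    { property: "label", type: "string", description: "Visible text" },
  ]),
);
```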

## Output — Extend

```markdown
## New Component: [Name]

### Problem
[What user need or gap this component addresses]

### Existing Patterns
| Related Component | Similarity | Why It's Not Enough |
|-------------------|------------|---------------------|
| [Component] | [What's shared] | [What's missing] |

### Proposed Design

#### API / Props
| Property | Type | Default | Description |
|----------|------|---------|-------------|
| [prop] | [type] | [default] | [description] |

#### Variants
| Variant | Use When | Visual |
|---------|----------|--------|
| [Variant] | [Scenario] | [Description] |

#### States
| State | Behavior | Notes |
|-------|----------|-------|
| Default | [Description] | — |
| Hover | [Description] | [Interaction] |
| Disabled | [Description] | Non-interactive |
| Loading | [Description] | [Animation] |

#### Tokens Used
- Colors: [Which tokens]
- Spacing: [Which tokens]
- Typography: [Which tokens]

### Accessibility
- **Role**: [ARIA role]
- **Keyboard**: [Expected interactions]
- **Screen reader**: [Announced as...]

### Open Questions
- [Decision that needs design review]
- [Edge case to resolve]
```
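
To check that a proposal fits the existing system, the "Tokens Used" list can be compared against the defined tokens, with each unknown token becoming an open question. This is a sketch; the token names and the `openTokenQuestions` function are hypothetical.

```typescript
type TokenCategory = "colors" | "spacing" | "typography";
type TokenList = Record<TokenCategory, string[]>;

// Hypothetical helper: one question per proposed token the system does not define.
function openTokenQuestions(proposed: TokenList, defined: TokenList): string[] {
  const categories: TokenCategory[] = ["colors", "spacing", "typography"];
  const questions: string[] = [];
  for (const category of categories) {
    for (const token of proposed[category]) {
      if (defined[category].indexOf(token) === -1) {
        questions.push(`Add ${token} to ${category}, or reuse an existing token?`);
      }
    }
  }
  return questions;
}

// Hypothetical token names.
const definedTokens: TokenList = {
  colors: ["color-brand", "color-danger"],
  spacing: ["space-sm", "space-md"],
  typography: ["font-size-md"],
};
const proposedTokens: TokenList = {
  colors: ["color-brand", "color-warning"],
  spacing: ["space-md"],
  typography: ["font-size-md"],
};

console.log(openTokenQuestions(proposedTokens, definedTokens).join("\n"));
// Add color-warning to colors, or reuse an existing token?
```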

## If Connectors Available

If **~~design tool** is connected:
- Audit components directly in the design tool (e.g., Figma), checking naming, variants, and token usage
- Pull component properties and layer structure for documentation

If **~~knowledge base** is connected:
- Search for existing component documentation and usage guidelines
- Publish updated documentation to your wiki

## Tips

1. **Start with an audit** — Know where you are before deciding where to go.
2. **Document as you build** — It's easier to document a component while designing it.
3. **Prioritize coverage over perfection** — 80% of components documented beats 100% of 10 components.
