---
name: research-synthesis
description: Synthesize user research into themes, insights, and recommendations. Use when you have interview transcripts, survey results, usability test notes, support tickets, or NPS responses that need to be distilled into patterns, user segments, and prioritized next steps.
argument-hint: "<research data, transcripts, or survey results>"
---

# /research-synthesis

> If you see unfamiliar placeholders or need to check which tools are connected, see [CONNECTORS.md](../../CONNECTORS.md).

Synthesize user research data into themes, insights, user segments, and prioritized recommendations. See the **user-research** skill for research methods, interview guides, and analysis frameworks.

## Usage

```
/research-synthesis $ARGUMENTS
```

## What I Accept

- Interview transcripts or notes
- Survey results (CSV, pasted data)
- Usability test recordings or notes
- Support tickets or feedback
- NPS/CSAT responses
- App store reviews
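
Survey exports often need a small calculation before synthesis starts. Here is a minimal sketch for NPS responses, using the standard bands (9-10 are promoters, 0-6 are detractors). The `nps_from_csv` helper, the `score` column name, and the sample rows are hypothetical; adjust them to match your export.

```python
import csv
import io


def nps_from_csv(text, column="score"):
    """Hypothetical helper: return (NPS, response count) from CSV text."""
    # Assumption: the export has one 0-10 rating per row in `column`.
    rows = csv.DictReader(io.StringIO(text))
    # Skip respondents who left the rating blank.
    scores = [int(row[column]) for row in rows if row[column].strip()]
    if not scores:
        raise ValueError("no NPS scores found")
    promoters = sum(s >= 9 for s in scores)
    detractors = sum(s <= 6 for s in scores)
    # NPS = % promoters minus % detractors, rounded to a whole number.
    return round(100 * (promoters - detractors) / len(scores)), len(scores)


# Made-up rows for illustration only; R6 did not answer.
sample = "respondent,score\nR1,10\nR2,9\nR3,8\nR4,6\nR5,9\nR6,\n"
print(nps_from_csv(sample))  # (40, 5)
```

Returning the response count alongside the score makes it easy to report the sample size, which matters when only a handful of people answered.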

## Output

```markdown
## Research Synthesis: [Study Name]
**Method:** [Interviews / Survey / Usability Test] | **Participants:** [X]
**Date:** [Date range] | **Researcher:** [Name]

### Executive Summary
[3-4 sentence overview of key findings]

### Key Themes

#### Theme 1: [Name]
**Prevalence:** [X of Y participants]
**Summary:** [What this theme is about]
**Supporting Evidence:**
- "[Quote]" — P[X]
- "[Quote]" — P[X]
**Implication:** [What this means for the product]

#### Theme 2: [Name]
[Same format]

### Insights → Opportunities

| Insight | Opportunity | Impact | Effort |
|---------|-------------|--------|--------|
| [What we learned] | [What we could do] | High/Med/Low | High/Med/Low |

### User Segments Identified
| Segment | Characteristics | Needs | Size |
|---------|----------------|-------|------|
| [Name] | [Description] | [Key needs] | [Rough %] |

### Recommendations
1. **[High-priority recommendation]**: [Why, based on which findings]
2. **[Medium-priority recommendation]**: [Why]
3. **[Lower-priority recommendation]**: [Why]

### Questions for Further Research
- [What we still don't know]

### Methodology Notes
[How the research was conducted, any limitations or biases to note]
```
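
The Insights → Opportunities table can be ordered so the strongest candidates come first. This sketch assumes one possible rule: highest impact first, with ties broken by lowest effort. The template does not prescribe an ordering, and the `opportunity_table` helper, its field names, and the sample rows are hypothetical.

```python
# Assumption: the three ratings are treated as a simple ordinal scale.
LEVELS = {"Low": 1, "Med": 2, "High": 3}


def opportunity_table(rows):
    """Hypothetical helper: render rows as the template's markdown table."""
    # Sort by impact descending, then by effort ascending.
    ranked = sorted(rows, key=lambda r: (-LEVELS[r["impact"]], LEVELS[r["effort"]]))
    lines = [
        "| Insight | Opportunity | Impact | Effort |",
        "|---------|-------------|--------|--------|",
    ]
    for r in ranked:
        cells = (r["insight"], r["opportunity"], r["impact"], r["effort"])
        lines.append("| " + " | ".join(cells) + " |")
    return "\n".join(lines)


# Made-up rows for illustration only.
rows = [
    {"insight": "A", "opportunity": "Fix A", "impact": "Med", "effort": "Low"},
    {"insight": "B", "opportunity": "Fix B", "impact": "High", "effort": "High"},
    {"insight": "C", "opportunity": "Fix C", "impact": "High", "effort": "Low"},
]
print(opportunity_table(rows))  # rows appear in the order C, B, A
```

The sorted table is a starting point for the Recommendations list; dependencies and the strength of the evidence may justify a different final order.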

## If Connectors Are Available

If **~~user feedback** is connected:
- Pull support tickets, feature requests, and NPS responses to supplement research data
- Cross-reference research themes against the complaints and requests users have submitted
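
One rough way to cross-reference themes is plain keyword matching over ticket text. This sketch assumes the tickets have already been pulled as strings; `tickets_per_theme`, the keyword sets, and the sample tickets are hypothetical and do not reflect any connector's API.

```python
import re


def tickets_per_theme(tickets, theme_keywords):
    """Hypothetical helper: count tickets that mention each theme."""
    counts = {theme: 0 for theme in theme_keywords}
    for text in tickets:
        # Compare whole lowercase words so partial matches do not count.
        words = set(re.findall(r"[a-z']+", text.lower()))
        for theme, keywords in theme_keywords.items():
            # A ticket counts at most once per theme but may match several.
            if words & keywords:
                counts[theme] += 1
    return counts


# Assumption: keywords are lowercase and chosen by the researcher.
themes = {"Navigation": {"find", "menu"}, "Export": {"export", "csv"}}
# Made-up tickets for illustration only.
tickets = [
    "Checkout button is hard to find",
    "Export to CSV timed out",
    "Cannot find the export option",
    "Where is the menu?",
]
print(tickets_per_theme(tickets, themes))  # {'Navigation': 3, 'Export': 2}
```

Keyword matching misses synonyms and ignores context, so read a sample of the matched tickets before citing the counts.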

If **~~product analytics** is connected:
- Validate qualitative findings with usage data and behavioral metrics
- Quantify the impact of identified pain points

If **~~knowledge base** is connected:
- Search for prior research studies and findings to compare against
- Publish the synthesis to your research repository

## Tips

1. **Include raw quotes**: Direct participant quotes make insights credible and memorable.
2. **Separate observations from interpretations**: "5 of 8 users clicked the wrong button" is an observation. "The button placement is confusing" is an interpretation.
3. **Quantify where possible**: "Most users" is vague. "7 of 10 users" is specific.
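
Tips 2 and 3 can be sketched together: store each observation separately from its interpretation, then count distinct participants per theme to get an "X of Y" figure. The `Note` record, the `prevalence` helper, and the sample notes are hypothetical, one possible way to structure coded research notes.

```python
from collections import defaultdict
from dataclasses import dataclass


@dataclass(frozen=True)
class Note:
    """Hypothetical record for one coded research note."""
    participant: str
    theme: str
    observation: str          # what was seen or said
    interpretation: str = ""  # what the researcher thinks it means


def prevalence(notes, total_participants):
    """Hypothetical helper: map each theme to an 'X of Y participants' label."""
    seen = defaultdict(set)
    for note in notes:
        # A set keeps one vocal participant from being counted twice.
        seen[note.theme].add(note.participant)
    return {
        theme: f"{len(people)} of {total_participants} participants"
        for theme, people in seen.items()
    }


# Made-up notes for illustration only; P1 appears twice under one theme.
notes = [
    Note("P1", "Button placement", "Clicked the wrong button", "Placement is confusing"),
    Note("P1", "Button placement", "Clicked the wrong button again"),
    Note("P2", "Button placement", "Clicked the wrong button"),
    Note("P3", "Load time", "Refreshed the page while waiting"),
]
print(prevalence(notes, 8)["Button placement"])  # 2 of 8 participants
```

The total is passed in explicitly because participants who produced no notes for any theme still belong in the denominator.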
