---
name: user-research
description: Plan, conduct, and synthesize user research. Trigger with "user research plan", "interview guide", "usability test", "survey design", "research questions", or when the user needs help with any aspect of understanding their users through research.
---

# User Research

Help plan, execute, and synthesize user research studies.

## Research Methods

| Method | Best For | Sample Size (participants) | Typical Duration |
|--------|----------|-------------|------|
| User interviews | Deep understanding of needs and motivations | 5-8 | 2-4 weeks |
| Usability testing | Evaluating a specific design or flow | 5-8 | 1-2 weeks |
| Surveys | Quantifying attitudes and preferences | 100+ | 1-2 weeks |
| Card sorting | Information architecture decisions | 15-30 | 1 week |
| Diary studies | Understanding behavior over time | 10-15 | 2-8 weeks |
| A/B testing | Comparing specific design choices | Set by power analysis (baseline rate, effect size, significance level, power) | 1-4 weeks |
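
The sample sizes in the table can be sanity-checked with standard formulas. This is a minimal sketch, assuming independent participants, normal approximations for proportions, and an A/B test with a binary outcome and two equal-sized variants. The function names and all example inputs (a 31% per-user detection rate, a 10% baseline, a 12% target) are hypothetical and should be replaced with values from the study at hand.

```python
from math import ceil, sqrt
from statistics import NormalDist


def problem_discovery_rate(n, p):
    """Usability testing: chance that at least one of n users hits a problem
    that each user independently hits with probability p."""
    return 1 - (1 - p) ** n


def survey_margin_of_error(n, p=0.5, confidence=0.95):
    """Surveys: margin of error for a proportion; p=0.5 is the worst case."""
    z = NormalDist().inv_cdf(1 - (1 - confidence) / 2)
    return z * sqrt(p * (1 - p) / n)


def ab_sample_size(p1, p2, alpha=0.05, power=0.80):
    """A/B testing: users needed per variant to detect a change from p1 to p2
    with a two-sided two-proportion z-test."""
    z_alpha = NormalDist().inv_cdf(1 - alpha / 2)
    z_power = NormalDist().inv_cdf(power)
    pooled = (p1 + p2) / 2
    null_sd = sqrt(2 * pooled * (1 - pooled))     # spread if variants are equal
    alt_sd = sqrt(p1 * (1 - p1) + p2 * (1 - p2))  # spread if they differ
    return ceil((z_alpha * null_sd + z_power * alt_sd) ** 2 / (p2 - p1) ** 2)


# All inputs below are hypothetical, for illustration only.
print(f"{problem_discovery_rate(5, 0.31):.2f}")  # 0.84
print(f"{survey_margin_of_error(100):.3f}")      # 0.098
print(ab_sample_size(0.10, 0.12))                # 3841
```

Under these assumptions, 100 survey responses give a margin of error of roughly ±10 percentage points. The A/B sample size grows roughly with the inverse square of the effect size, which is why that row has no fixed number.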

## Interview Guide Structure

1. **Warm-up** (5 min): Build rapport, explain the session
2. **Context** (10 min): Understand the participant's current workflow
3. **Deep dive** (20 min): Explore the study's core research questions
4. **Reaction** (10 min): Show concepts or prototypes and gather feedback
5. **Wrap-up** (5 min): Ask whether anything was missed, thank the participant

## Analysis Framework

- **Affinity mapping**: Group observations into themes
- **Impact/effort matrix**: Prioritize findings by expected impact and the effort needed to address them
- **Journey mapping**: Visualize the user experience over time
- **Jobs to be done**: Understand what users are hiring your product to do
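
The bookkeeping behind affinity mapping and the impact/effort matrix can be sketched in code. This is one possible approach, assuming researchers have already assigned a theme to each observation and scored impact and effort on a 1-5 scale. The function names, quadrant labels, threshold, and sample data are all hypothetical.

```python
from collections import defaultdict


def theme_reach(observations):
    """Count distinct participants per theme, most widespread theme first."""
    participants = defaultdict(set)
    for participant, theme, _note in observations:
        participants[theme].add(participant)
    counts = ((theme, len(people)) for theme, people in participants.items())
    # Sort by descending count, then alphabetically to break ties.
    return sorted(counts, key=lambda item: (-item[1], item[0]))


def quadrant(impact, effort, threshold=3):
    """Place a finding in the matrix; scores at or above the assumed
    threshold count as high."""
    if impact >= threshold:
        return "major project" if effort >= threshold else "quick win"
    return "deprioritize" if effort >= threshold else "fill-in"


# Hypothetical placeholder data: (participant, theme, note).
observations = [
    ("P1", "export", "Could not find the export button"),
    ("P2", "export", "Copied rows by hand"),
    ("P1", "export", "Asked which formats are supported"),
    ("P3", "onboarding", "Skipped the tutorial"),
]

print(theme_reach(observations))     # [('export', 2), ('onboarding', 1)]
print(quadrant(impact=4, effort=2))  # quick win
```

Counting distinct participants rather than raw notes keeps one talkative participant from inflating a theme.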

## Deliverables

- Research plan (objectives, methods, timeline, participants)
- Interview guide (questions, probes, activities)
- Synthesis report (themes, insights, recommendations)
- Highlight reel (key quotes and observations)
