---
name: ux-copy
description: Write or review UX copy — microcopy, error messages, empty states, CTAs. Trigger with "write copy for", "what should this button say?", "review this error message", or when naming a CTA, wording a confirmation dialog, filling an empty state, or writing onboarding text.
argument-hint: "<context or copy to review>"
---

# /ux-copy

> If you see unfamiliar placeholders or need to check which tools are connected, see [CONNECTORS.md](../../CONNECTORS.md).

Write or review UX copy for any interface context.

## Usage

```
/ux-copy $ARGUMENTS
```

## What I Need From You

- **Context**: What screen, flow, or feature?
- **User state**: What is the user trying to do? How are they feeling?
- **Tone**: Formal, friendly, playful, reassuring?
- **Constraints**: Character limits, platform guidelines?

## Principles

1. **Clear**: Say exactly what you mean. No jargon, no ambiguity.
2. **Concise**: Use the fewest words that convey the full meaning.
3. **Consistent**: Same terms for the same things everywhere.
4. **Useful**: Every word should help the user accomplish their goal.
5. **Human**: Write like a helpful person, not a robot.

## Copy Patterns

### CTAs
- Start with a verb: "Start free trial", "Save changes", "Download report"
- Be specific: "Create account", not "Submit"
- Match the label to the outcome: the button should do exactly what it says
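
The first two CTA rules are mechanical enough to check automatically. This is a minimal sketch, assuming a hypothetical `review_cta` helper and two hypothetical word lists that you would replace with your product's own vocabulary.

```python
from typing import Optional

# Assumption: both word lists are hypothetical starters, not a standard.
ACTION_VERBS = {"start", "save", "download", "create", "delete", "keep"}
GENERIC_LABELS = {"submit", "ok", "click here"}


def review_cta(label: str) -> Optional[str]:
    """Hypothetical helper: return the first problem found, or None."""
    text = label.strip().lower()
    if not text:
        return "Label is empty"
    if text in GENERIC_LABELS:
        return "Too generic: name the outcome"
    # Only the first word is compared against the verb list.
    if text.split()[0] not in ACTION_VERBS:
        return "Does not start with a known action verb"
    return None


print(review_cta("Create account"))  # None
print(review_cta("Submit"))  # Too generic: name the outcome
```

A check like this cannot tell whether the label matches what the button really does, so that rule still needs a human reviewer.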

### Error Messages
Structure: What happened + Why + How to fix
- "Payment declined. Your card was declined by your bank. Try a different card or contact your bank."
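
One way to keep all three parts in every error is to store them as separate required fields. This is a minimal sketch; the `ErrorCopy` type and the upload strings (including the 10 MB limit) are hypothetical.

```python
from dataclasses import dataclass


@dataclass(frozen=True)
class ErrorCopy:
    """Hypothetical container for a three-part error message."""

    what: str  # What happened
    why: str  # Why it happened
    fix: str  # How the user can recover

    def __post_init__(self) -> None:
        # Reject messages that leave any part blank.
        for name in ("what", "why", "fix"):
            if not getattr(self, name).strip():
                raise ValueError(f"Error copy is missing '{name}'")

    def render(self) -> str:
        # Join the parts in the fixed order: what, why, fix.
        return " ".join((self.what, self.why, self.fix))


# Assumption: example strings and the size limit are made up for illustration.
upload_error = ErrorCopy(
    what="Upload failed.",
    why="The file is larger than 10 MB.",
    fix="Choose a smaller file and try again.",
)
print(upload_error.render())
```

Separate fields also make a missing "how to fix" easy to spot in review.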

### Empty States
Structure: What this is + Why it's empty + How to start
- "No projects yet. Create your first project to start collaborating with your team."
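
Because the copy has to say why the view is empty, the same screen may need different text for different causes. This is a minimal sketch, assuming two hypothetical causes (nothing created yet, or a search with no matches) and a hypothetical `empty_state` helper.

```python
def empty_state(total_projects: int, query: str = "") -> str:
    """Hypothetical helper: pick copy for a project list with nothing to show."""
    if total_projects == 0:
        # First use: nothing exists yet, so point to the create action.
        return "No projects yet. Create your first project to get started."
    if query:
        # Projects exist, but the search hid them all, so suggest changing it.
        return f'No projects match "{query}". Try a different search term.'
    raise ValueError("The list has visible projects, so it is not empty")


print(empty_state(0))
print(empty_state(5, query="budget"))
```

Telling someone with five projects to "create your first project" would misstate why the list is empty, which is the mistake the branch avoids.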

### Confirmation Dialogs
- Make the action clear: "Delete 3 files?" not "Are you sure?"
- Describe consequences: "This can't be undone"
- Label buttons with the action: "Delete files" / "Keep files" not "OK" / "Cancel"
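
The three rules above can be applied together when the dialog is built from the item count. This is a minimal sketch, assuming English-only plurals and a hypothetical `delete_dialog` helper with made-up field names.

```python
def delete_dialog(count: int) -> dict[str, str]:
    """Hypothetical helper: build copy for a file-deletion confirmation."""
    if count < 1:
        raise ValueError("Nothing to delete")
    # Assumption: English plural rule only; other languages need their own rules.
    noun = "file" if count == 1 else "files"
    return {
        "title": f"Delete {count} {noun}?",  # Names the action and its scope
        "body": "This can't be undone.",  # States the consequence
        "confirm": f"Delete {noun}",  # Button labels repeat the action
        "cancel": f"Keep {noun}",
    }


print(delete_dialog(3)["title"])  # Delete 3 files?
```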

### Tooltips
- Keep them short and helpful; never restate what the label already makes obvious

### Loading States
- Reduce anxiety by saying what is happening and what to expect: "Uploading 3 files. This may take a minute."

### Onboarding
- Use progressive disclosure: introduce one concept at a time, when the user needs it

## Voice and Tone

Adapt tone to context:
- **Success**: Celebratory but not over the top
- **Error**: Empathetic and helpful
- **Warning**: Clear and actionable
- **Neutral**: Informative and concise

## Output

```markdown
## UX Copy: [Context]

### Recommended Copy
**[Element]**: [Copy]

### Alternatives
| Option | Copy | Tone | Best For |
|--------|------|------|----------|
| A | [Copy] | [Tone] | [When to use] |
| B | [Copy] | [Tone] | [When to use] |
| C | [Copy] | [Tone] | [When to use] |

### Rationale
[Why this copy works — user context, clarity, action-orientation]

### Localization Notes
[Anything translators should know — idioms to avoid, character expansion, cultural context]
```
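
For the character-expansion part of the Localization Notes, a rough estimate can flag labels that may overflow once translated. This is a minimal sketch; the `may_overflow` helper, the 1.3 expansion factor, and the 18-character limit are all assumptions to replace with figures from your translators and design.

```python
import math

# Assumption: hypothetical factor; real expansion varies by language and string length.
EXPANSION_FACTOR = 1.3


def may_overflow(label: str, limit: int, factor: float = EXPANSION_FACTOR) -> bool:
    """Hypothetical helper: True if the estimated translation exceeds the limit."""
    # len() counts code points, not rendered width, so this is only an estimate.
    estimated_length = math.ceil(len(label) * factor)
    return estimated_length > limit


print(may_overflow("Save changes", limit=18))  # False
print(may_overflow("Download report", limit=18))  # True
```

A label that trips the check is a candidate for shorter copy or a note to translators, not proof that it will overflow.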

## If Connectors Are Available

If **~~knowledge base** is connected:
- Pull your brand voice guidelines and content style guide
- Check for existing copy patterns and terminology standards

If **~~design tool** is connected:
- View the screen context in Figma to understand the full user flow
- Check character limits and layout constraints from the design

## Tips

1. **Be specific about context**: "Error message when payment fails" is better than "error message."
2. **Share your brand voice**: "We're professional but warm" helps me match your tone.
3. **Consider the user's emotional state**: Error messages need empathy. Success messages can celebrate.
